# Chat SDK × Claude Managed Agents analyst

Long-running Node server (Hono): browser chat with a sessions sidebar (`useChat` → `/api/chat`) → Chat SDK web adapter `onDirectMessage` → one Managed Agents session per conversation, where **the conversation ID is the session ID** (no mapping, no database; the sidebar is `sessions.list`, transcript replay is `sessions.events.list`) → a held session event stream (opened with `event_deltas` token previews, always on) feeds each fragment back onto the same HTTP response while `/api/activity` streams the tool calls and thinking the page shows as a live feed. Each research turn closes with a kept tool-call trace (a fenced ` ```tools ` message the page renders as a collapsible list, re-derived from the event log on replay -- `toolsFence` in `src/brief.ts`) and a Chat SDK JSX card ("Brief ready", `src/card.tsx`) whose web fallback the page renders as a styled card.

```
sidebar ──▶ GET/POST /api/sessions ─────▶ /v1/sessions (list, create)
        ──▶ GET /api/history ───────────▶ /v1/sessions/{id}/events (replay)

browser (useChat) ──▶ POST /api/chat ──▶ onDirectMessage
                                              │ conversation ID
                                              │ = session ID          ┌───────────────────┐
   held HTTP response ◀── thread.post() ◀─────┴──▶ session ──────────▶│ analyst (opus)    │
   (the reply types itself out,               │                       │ web search, fetch │
    then the "brief ready" card)              │                       └───────────────────┘
   /api/activity (SSE) ◀── TurnHooks.activity ┘    event_start / event_delta,
   (web_search: ..., thinking)                     agent.message, tool_use
```
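
Because replay reads the same event log the live turn produced, the tool-call trace can be a pure function of a turn's events. A minimal sketch of that idea, not the actual `toolsFence`: the `LoggedEvent` and `buildToolsTrace` names and the one-call-per-line format are this sketch's own.

```typescript
// Simplified event shape; take the full types from the SDK.
type LoggedEvent =
  | { type: "agent.tool_use"; name: string; input: Record<string, unknown> }
  | { type: "agent.message"; content: { type: "text"; text: string }[] };

// Three backticks, the delimiter of a Markdown code fence.
const FENCE = "`".repeat(3);

// Hypothetical helper: returns the fenced "tools" message, or null if the turn used no tools.
function buildToolsTrace(turn: LoggedEvent[]): string | null {
  const lines: string[] = [];
  for (const event of turn) {
    if (event.type !== "agent.tool_use") continue;
    // JSON.stringify escapes newlines, so tool input cannot spill onto a new line and close the fence.
    lines.push(`${event.name}: ${JSON.stringify(event.input)}`);
  }
  if (lines.length === 0) return null;
  return [`${FENCE}tools`, ...lines, FENCE].join("\n");
}
```

Calling one function like this on both the live events and the replayed ones keeps the two views identical without storing the trace anywhere.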

Needs `@anthropic-ai/sdk` ≥ 1.0 (`event_deltas` and `accumulateManagedAgentsEvent`); streaming is gated per org while the 2026-07-01 update rolls out (`skill.md`, "Token previews are gated per org").
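
Since previews may or may not arrive, the bridge has to produce the right text either way. A minimal sketch of one way to reconcile them: the final `agent.message` is authoritative and shares an ID with its previews. `Output` and `createReconciler` are hypothetical, and plain string concatenation stands in for `accumulateManagedAgentsEvent`.

```typescript
// Simplified event shapes; the full types come from the SDK.
type StreamEvent =
  | { type: "event_start"; event: { id: string; type: string } }
  | { type: "event_delta"; event_id: string; delta: { index: number; content: { text: string } } }
  | { type: "agent.message"; id: string; content: { type: "text"; text: string }[] };

// What to do with the visible reply: extend it, or overwrite it.
type Output = { kind: "append" | "replace"; text: string };

// Hypothetical helper: returns a handler that maps each event to an output (or null for nothing).
function createReconciler(): (event: StreamEvent) => Output | null {
  const previews = new Map<string, string>(); // text already shown, per event ID

  return (event) => {
    switch (event.type) {
      case "event_start":
        previews.set(event.event.id, "");
        return null;
      case "event_delta": {
        const fragment = event.delta.content.text;
        previews.set(event.event_id, (previews.get(event.event_id) ?? "") + fragment);
        return { kind: "append", text: fragment };
      }
      case "agent.message": {
        // With previews gated off nothing was shown, so the whole message is the remainder.
        const text = event.content.map((block) => block.text).join("");
        const shown = previews.get(event.id) ?? "";
        previews.delete(event.id);
        if (!text.startsWith(shown)) return { kind: "replace", text };
        const rest = text.slice(shown.length);
        return rest === "" ? null : { kind: "append", text: rest };
      }
    }
  };
}
```

A gated org needs no separate code path: the reply just arrives in one piece instead of typing itself out.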

## When the user asks to set this up, get it working, or debug it

1. **Invoke `/claude-api` first.** That skill loads the full Managed Agents API reference (agents, sessions, environments, events, webhooks, outcomes, multiagent, vaults, memory stores). Use it as the source of truth for any SDK call you write or edit. Don't guess field names.
2. **Read `./skill.md`** and walk the user through it step by step. It has the ordered checklist, the debugging table, and every gotcha:
   - the awaited handler, and why fire-and-forget breaks here
   - preview reconciliation
   - sessions-as-state and the `ownedSession` check on browser-supplied conversation IDs
   - `getUser` as the single auth boundary for all four API routes
   - the never-stored card and its strict client-side validation
   - the streaming org gate
   - proxies reaping the held response
3. **After the base bot works, offer extensions.** Ask the user which (if any) they want, then edit `setup/agent-config.ts`, `setup/create-agent.ts`, and/or `src/managed-agents.ts` accordingly:
   - **Multiagent red-team pass**: a second toolless reviewer agent on the analyst's roster (`multiagent: {type: "coordinator", agents: [...]}`) that critiques every draft brief in a session thread; the handoff events (`session.thread_created`, `agent.thread_message_sent/received`) arrive on the same stream the bridge already reads, so they can feed the activity feed
   - **Memory store**: the analyst remembers the user's interests and past briefs across sessions (`resources: [{type: "memory_store", ...}]` on `sessions.create`)
   - **Outcomes**: rubric-grade each brief before it sends (`user.define_outcome` event instead of `user.message`)
   - **GitHub repo mount**: research an open-source repo from the inside (`resources: [{type: "github_repository", ...}]`)
   - **MCP tools**: wire an external data MCP server (`mcp_servers` + `mcp_toolset` on the agent, credentials via a vault, `vault_ids` on the session)
   - **Another surface**: add the Slack, Teams, Discord, Telegram, or WhatsApp adapter next to the web one in `src/bot.ts`. The bridge doesn't change: the JSX card starts rendering natively, though the fenced tool-call trace stays raw text (filter or restyle it per surface). The handler does change, because these are webhook surfaces. It must ack in seconds and post later, so dispatch their turns fire-and-forget instead of awaiting them. It must also create a session per new platform thread and keep that mapping, since the web shortcut of conversation-ID-as-session-ID doesn't carry over (see `skill.md`, "Two held streams")
   - **Re-enable bash**: only with an approval surface. It's disabled because the agent reads untrusted web pages (see `skill.md`, "Why bash is off")

   Pull exact shapes from the `/claude-api` skill's `shared/managed-agents-*.md` docs.
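
The web handler and a webhook handler differ in two places: how they find the session, and whether they wait for the turn. A minimal sketch of that contrast, with every name below hypothetical. `isOwned` stands in for the `ownedSession` check (its real criterion is in `skill.md`), and an in-memory `Map` stands in for whatever store keeps the thread mapping.

```typescript
// Hypothetical dependencies; in the app these would wrap the SDK calls and the bridge.
interface Deps {
  isOwned(userId: string, sessionId: string): Promise<boolean>;
  createSession(): Promise<string>;
  runTurn(sessionId: string, text: string): Promise<void>;
}

// Web: the conversation ID is the session ID, but it comes from the browser, so check it first.
async function handleWebMessage(
  deps: Deps,
  userId: string,
  conversationId: string,
  text: string,
): Promise<void> {
  if (!(await deps.isOwned(userId, conversationId))) {
    throw new Error("session not found");
  }
  // Awaited: the reply streams onto this request's response, so the handler must not return early.
  await deps.runTurn(conversationId, text);
}

// Webhook: one session per platform thread, and the handler returns before the turn runs.
function makeWebhookHandler(deps: Deps): (threadId: string, text: string) => void {
  // Assumption: in-memory only, so the mapping is lost on restart.
  const sessions = new Map<string, Promise<string>>();

  return (threadId, text) => {
    let session = sessions.get(threadId);
    if (!session) {
      // Store the promise so two quick messages in a new thread share one session.
      session = deps.createSession();
      sessions.set(threadId, session);
      // Forget a failed creation so the next message can retry.
      session.catch(() => sessions.delete(threadId));
    }
    // Fire-and-forget: nobody awaits this chain, so errors are caught and logged here.
    session
      .then((id) => deps.runTurn(id, text))
      .catch((err) => console.error(`turn failed for thread ${threadId}:`, err));
  };
}
```

A real deployment would persist the thread mapping; otherwise a restart starts every existing thread on a fresh session.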

Provision the agent once with `npm run setup`, then start the server with `npm run dev` and open `http://localhost:3000`.
