# Chat SDK × Claude Managed Agents

A research analyst in a browser chat window. Vercel's [Chat SDK](https://chat-sdk.dev/) owns the chat surface. One persistent [Managed Agents](https://platform.claude.com/docs/en/managed-agents/overview) session per conversation owns the research, streaming its reply token by token while a live feed shows the tool calls it makes. Each turn's tool calls stay in the transcript as a collapsible trace.

The Chat SDK is a universal chat layer: one type-safe handler, 15+ adapters, from Slack and Teams to Discord and WhatsApp. This demo uses its web adapter, so there is no chat platform to register with: no Slack or WhatsApp app, no webhook to verify, no tunnel. The only credential is Anthropic auth. Managed Agents runs the agent behind it, all server-side: the tool loop, the sandboxed web research, session state, and optional memory stores.

The server stores nothing: the `useChat` conversation ID is a Managed Agents session ID. The sidebar is the sessions API. Transcripts replay from the session's event log. Compaction and prompt caching happen inside the session.

Swapping a few lines in `src/bot.ts` moves the analyst to another surface: set up the platform's app following the [adapter docs](https://chat-sdk.dev/adapters), then see the porting notes (`skill.md`, "Two held streams, no webhooks"). That port is already done for Slack as a deployable template ("The same analyst in Slack", below). Design notes live in [`CLAUDE.md`](./CLAUDE.md) and [`skill.md`](./skill.md).

## Quickstart

Needs Node 22.9 or later (the release that added the `--env-file-if-exists` flag the npm scripts use) and Anthropic auth (an API key, or a one-time `ant auth login`).

```bash
cd managed-agents/chat-sdk
claude "walk me through setting up the Chat SDK and Claude Managed Agents"
```

Claude reads [`skill.md`](./skill.md) and drives the whole setup. Or run the steps yourself:

```bash
npm install
cp .env.example .env      # add ANTHROPIC_API_KEY, or skip it after `ant auth login`
npm run setup             # one-time: creates the agent + environment; paste the printed IDs into .env
npm run dev               # open http://localhost:3000 and ask for a brief on any topic
```

Token previews (`event_deltas`) are gated per organization while the 2026-07-01 Managed Agents update rolls out. If your organization does not have access yet, everything still works, but replies arrive whole instead of streaming.
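
One way a single code path can cover both cases is to treat previews as optional and the final message as authoritative. This is a sketch under that assumption: `ReplyEvent` and `bubbleStates` are hypothetical names, not the shape of `event_deltas` or the logic in `src/managed-agents.ts`.

```ts
// Hypothetical reply events: zero or more previews, then one final message.
type ReplyEvent =
  | { kind: "preview"; text: string }
  | { kind: "final"; text: string };

// Return the text the chat bubble shows after each event.
function bubbleStates(events: ReplyEvent[]): string[] {
  const states: string[] = [];
  let shown = "";
  for (const item of events) {
    // Previews append to what is shown; the final message replaces it.
    shown = item.kind === "preview" ? shown + item.text : item.text;
    states.push(shown);
  }
  return states;
}

// With previews, the bubble fills in step by step.
const streamed = bubbleStates([
  { kind: "preview", text: "Sol" },
  { kind: "preview", text: "ar" },
  { kind: "final", text: "Solar brief" },
]); // ["Sol", "Solar", "Solar brief"]

// Without previews, the same reply lands in one step.
const whole = bubbleStates([{ kind: "final", text: "Solar brief" }]); // ["Solar brief"]
```

Both runs end on the same text, so the gate changes only how the reply appears, not what it says.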

## Configuration

The npm scripts read every setting from `.env` (via `--env-file-if-exists`):

| Variable | Required | What it does |
|---|---|---|
| `ANTHROPIC_API_KEY` | no | API key from [platform.claude.com](https://platform.claude.com/). Skip it after `ant auth login`: the SDK discovers CLI credentials |
| `CLAUDE_AGENT_ID` | yes | The analyst agent, printed by `npm run setup` |
| `CLAUDE_ENVIRONMENT_ID` | yes | The agent's sandbox environment, printed by `npm run setup` |
| `PORT` | no | Where the server listens (default `3000`). The chat UI is served from the same port |
| `HOST` | no | Bind address (default `127.0.0.1`). Set `0.0.0.0` only after replacing the demo `getUser` |
| `QUICKSTART_MODEL` | no | Overrides the agent's model, applied by `npm run setup` and `npm run update-agent` |
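
For orientation, a sketch of a filled-in `.env` for local use. The variable names and defaults come from the table; every other value is a placeholder, and `.env.example` may be laid out differently.

```bash
# Placeholder: omit this line after `ant auth login`
ANTHROPIC_API_KEY=your-api-key

# Placeholders: paste the IDs printed by `npm run setup`
CLAUDE_AGENT_ID=your-agent-id
CLAUDE_ENVIRONMENT_ID=your-environment-id

# Optional: these are the defaults
PORT=3000
HOST=127.0.0.1
```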

| Command | What it does |
|---|---|
| `npm run setup` | One-time provisioning: creates the agent and its environment, prints their IDs |
| `npm run update-agent` | Pushes an edited `setup/agent-config.ts` onto the existing agent as a new version |
| `npm run dev` | Runs the server, restarting on change. Edits to `web/` apply on browser reload |
| `npm start` | Runs the server once, no watcher |

The agent's entire identity (name, model, and system prompt) lives in `setup/agent-config.ts`. After editing it, run `npm run update-agent`: re-running `npm run setup` would create a duplicate agent.
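
A rough sketch of how that identity and the `QUICKSTART_MODEL` override could fit together. The field names, values, and `resolveConfig` helper are hypothetical; check `setup/agent-config.ts` for the real shape.

```ts
// Hypothetical shape: the three parts of the agent's identity.
type AgentConfig = { name: string; model: string; system: string };

// Placeholder values, not the ones this repo ships.
const baseConfig: AgentConfig = {
  name: "research-analyst",
  model: "default-model-id",
  system: "You are a research analyst.",
};

// Apply QUICKSTART_MODEL when it is set. `||` also falls back on an empty value.
function resolveConfig(env: Record<string, string | undefined>): AgentConfig {
  return { ...baseConfig, model: env["QUICKSTART_MODEL"] || baseConfig.model };
}
```

A setup or update script would call something like `resolveConfig(process.env)`, leaving the name and system prompt untouched.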

## Deployment

- The demo `getUser` in `src/bot.ts` trusts every caller, which is why the default bind is loopback. Replace it with your real session lookup before setting `HOST`, and keep platform-level access protection on any deploy that ships before that replacement. See "getUser is the security boundary" in `skill.md`.
- Run `npm start` with `HOST=0.0.0.0` to serve from one long-lived process, which holds streams open as long as a turn needs.
- The `/api` routes are one platform-neutral [Hono](https://hono.dev/) app (`src/app.ts`), so this runs anywhere that can host a Hono app: mount `deployedApi()` and serve the page statically. The binding constraint is request duration rather than the runtime, since `/api/chat` stays open for the whole turn and serverless caps are often measured in seconds. The [Vercel Services guide](https://vercel.com/kb/guide/claude-managed-agents-vercel-services) works through it end to end: the page and the API as two [services](https://vercel.com/docs/services) in one project, `vercel.json` rewrites for `/api/*`, the function max duration a held response needs, and the `server.ts` and Vite config this repo does not ship.
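
A minimal sketch of a `getUser` replacement, assuming it receives a Fetch-style request and can return `null` to reject a caller. That signature, the `app_session` cookie name, and the `lookupSession` helper are all assumptions: match them to the web adapter's contract and your own auth system.

```ts
// Hypothetical user shape.
type User = { id: string };

// The one part of a Fetch-style Request this sketch reads.
type RequestLike = { headers: { get(name: string): string | null } };

// Hypothetical helper: resolves a session token against your auth store.
type LookupSession = (token: string) => Promise<User | null>;

// Return one cookie's raw value from a Cookie header, or null if it is absent.
function readCookie(header: string | null, cookieName: string): string | null {
  for (const part of (header ?? "").split(";")) {
    const [key, ...rest] = part.trim().split("=");
    if (key === cookieName && rest.length > 0) return rest.join("=");
  }
  return null;
}

// Build a getUser that fails closed: a missing or unknown token yields no user.
function makeGetUser(lookupSession: LookupSession) {
  return async (request: RequestLike): Promise<User | null> => {
    // "app_session" is a hypothetical cookie name.
    const token = readCookie(request.headers.get("cookie"), "app_session");
    return token ? lookupSession(token) : null;
  };
}
```

The user ID comes from the server-side lookup, never from a value the browser can choose.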

## The same analyst in Slack

[`vercel-labs/cma-chat-sdk`](https://github.com/vercel-labs/cma-chat-sdk) is this analyst on Slack.

[![Deploy with Vercel](https://vercel.com/button)](https://vercel.fyi/cma-and-chat-sdk-template)

The deploy flow helps you create a Slack app and a Redis store, then asks for `ANTHROPIC_API_KEY`, `CLAUDE_AGENT_ID`, and `CLAUDE_ENVIRONMENT_ID`. Get all three from the [Claude Console](https://platform.claude.com/), or run the template's setup script to get the two IDs.

Clone the repository you created from the template, then ask Claude to help you customize it:

```bash
git clone https://github.com/<your-account>/claude-research-analyst
cd claude-research-analyst
claude "retune the analyst's model and system prompt, then publish the new version"
```

## Files

| File | What it does |
|---|---|
| `setup/agent-config.ts` | Model + system prompt: the agent's entire behavior |
| `setup/create-agent.ts` | One-time provisioning: the analyst agent and its environment |
| `setup/update-agent.ts` | Pushes the edited config onto the existing agent as a new version |
| `src/app.ts` | The platform-neutral API core: `/api/chat`, `/api/sessions`, `/api/history`, `/api/activity` |
| `src/main.ts` | The local Node host: the chat page plus the API core, served by one process |
| `src/bot.ts` | Chat SDK instance, web adapter, `getUser` (the auth boundary), message handler |
| `src/managed-agents.ts` | The bridge: the turn loop, token previews, the session ownership check |
| `src/sessions.ts` | The sidebar's data source: list, create, and replay sessions |
| `src/card.tsx` | The "brief ready" JSX card and its web fallback |
| `src/brief.ts` | Shared card and trace formats: what the server writes and the page renders |
| `src/activity.ts` | In-process fan-out of turn activity to live subscribers |
| `web/` | The chat page: React + `useChat`, the sidebar, the activity feed, bundled by esbuild |
| `skill.md` | Setup walkthrough, gotchas, debugging |
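
The in-process fan-out listed for `src/activity.ts` can be pictured as a per-session set of listeners. This is a sketch of the general pattern; `Activity`, `subscribe`, and `publish` are hypothetical names, not that file's exports.

```ts
// Hypothetical activity record for the live feed.
type Activity = { tool: string; status: "started" | "finished" };
type Listener = (activity: Activity) => void;

// Session ID -> the listeners currently watching that session.
const listeners = new Map<string, Set<Listener>>();

// Register a listener and return a function that removes it.
function subscribe(sessionId: string, listener: Listener): () => void {
  const group = listeners.get(sessionId) ?? new Set<Listener>();
  listeners.set(sessionId, group);
  group.add(listener);
  return () => {
    group.delete(listener);
    // Drop the entry once its last listener leaves, so the map does not grow forever.
    if (group.size === 0 && listeners.get(sessionId) === group) listeners.delete(sessionId);
  };
}

// Deliver to current listeners only. Nothing is buffered for late subscribers.
function publish(sessionId: string, activity: Activity): void {
  listeners.get(sessionId)?.forEach((listener) => listener(activity));
}
```

Because the map lives in memory, a subscriber in this sketch only sees activity published by the same process.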

## Resources

- [Build Claude Managed Agents with Vercel Services guide](https://vercel.com/kb/guide/claude-managed-agents-vercel-services)
- [Build Claude Managed Agents with Chat SDK guide](https://vercel.com/kb/guide/claude-managed-agents-chat-sdk)
- [Claude Managed Agents documentation](https://platform.claude.com/docs/en/managed-agents/overview)
- [Chat SDK documentation](https://chat-sdk.dev/docs)
