# Setup tips & tricks: Chat SDK web adapter × Claude Managed Agents

Things that aren't obvious from the docs and tend to cost debugging time.

---

## Mental model

### The conversation ID is the session ID

Every browser conversation is a DM on a durable thread (`web:{userId}:{conversationId}`), and in this quickstart the `conversationId` half is a Managed Agents session ID, verbatim. The page creates the session first (`POST /api/sessions` → `sessions.create()`), hands the returned ID to `useChat` as its `threadId`, and every message in that conversation lands in that session. There is no mapping table: the bridge decodes the session ID back out of the thread ID (`adapters.web.decodeThreadId`) and uses it directly.

That makes the Managed Agents API the entire conversation store:

- The sidebar is `sessions.list({ agent_id })` -- server-side filter, archived sessions excluded by default.
- Opening an old chat is `sessions.events.list()`: `user.message` and `agent.message` events become bubbles again (`src/sessions.ts`). The session also holds all research context server-side, so follow-ups into a replayed chat work -- the analyst remembers what it already researched.
- The first message of a fresh conversation doubles as its title: it travels as `useChat` message metadata and the bridge writes it with `sessions.update()`, so the sidebar and the Console agree on what the chat is about.
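The decode and replay steps can be sketched as two pure functions. This is an illustration, not the code in `src/sessions.ts`: `sessionIdFromThread` is a hypothetical stand-in for `adapters.web.decodeThreadId`, `toBubbles` is a hypothetical name, and the event shape (a `type` plus an array of content blocks) is an assumption.

```typescript
// Assumed event shape: a type tag plus optional content blocks.
interface SessionEvent {
  type: string;
  content?: { type: string; text?: string }[];
}

interface Bubble {
  role: "user" | "assistant";
  text: string;
}

// Hypothetical stand-in for adapters.web.decodeThreadId.
// Assumes the user ID contains no ":".
function sessionIdFromThread(threadId: string): string {
  const [prefix, userId, ...rest] = threadId.split(":");
  if (prefix !== "web" || !userId || rest.length === 0) {
    throw new Error(`not a web thread ID: ${threadId}`);
  }
  return rest.join(":"); // the conversation ID is the session ID, verbatim
}

// Hypothetical replay step: keep message events, skip everything else.
function toBubbles(events: SessionEvent[]): Bubble[] {
  const bubbles: Bubble[] = [];
  for (const event of events) {
    if (event.type !== "user.message" && event.type !== "agent.message") continue;
    const text = (event.content ?? [])
      .map((block) => (block.type === "text" ? (block.text ?? "") : ""))
      .join("");
    bubbles.push({ role: event.type === "user.message" ? "user" : "assistant", text });
  }
  return bubbles;
}
```

Neither function reads or writes local state, which is what lets any server instance rebuild a transcript from the event list alone.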

The server keeps nothing. `createMemoryState()` in `src/bot.ts` holds only Chat SDK internals (message dedup, locks), and `persistMessageHistory: false` keeps the adapter from caching message bodies there too -- the browser holds the live transcript, the session holds the durable one.

### Never trust a conversation ID

The flip side of "the browser sends a session ID" is that the browser controls that ID. It becomes an API path parameter, and the server's Anthropic credentials can see every session in the workspace -- including other agents' sessions. `ownedSession()` in `src/managed-agents.ts` is the gate every session-touching route goes through: the ID must look like an ID, resolve to a session, belong to this quickstart's agent, and not be archived. When the check fails, `/api/history` returns 404 and `runTurn` refuses the turn. If you fork this, keep that function in the path of anything that takes a conversation ID from a client.
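A minimal sketch of those four checks, in order. `checkOwnership`, the `SessionRecord` fields, the ID pattern, and the injected `lookup` are all assumptions made for illustration; the real `ownedSession()` reads whatever the SDK returns.

```typescript
// Hypothetical, simplified view of a session.
interface SessionRecord {
  id: string;
  agentId: string;
  archived: boolean;
}

// Assumed to resolve to null when the API does not know the ID.
type SessionLookup = (id: string) => Promise<SessionRecord | null>;

// Assumed ID shape: excludes "/", ".", "?" and "%", so it cannot alter the API path.
const ID_PATTERN = /^[A-Za-z0-9_-]{1,128}$/;

async function checkOwnership(
  id: string,
  ourAgentId: string,
  lookup: SessionLookup,
): Promise<SessionRecord | null> {
  if (!ID_PATTERN.test(id)) return null; // 1. looks like an ID (before any API call)
  const session = await lookup(id);
  if (session === null) return null; // 2. resolves
  if (session.agentId !== ourAgentId) return null; // 3. belongs to this agent
  if (session.archived) return null; // 4. not archived
  return session;
}
```

Returning the same `null` for every failure means a caller probing IDs cannot tell "does not exist" from "belongs to another agent".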

### Two held streams, no webhooks

`useChat` POSTs to `/api/chat` and the web adapter answers with a response stream it keeps open until the handler returns. Inside the handler, the bridge holds an Anthropic SSE stream open for the same turn and forwards each `agent.message` with `thread.post()`, which the adapter writes onto the response as its own text part. So the acknowledgment renders in the browser within seconds and the brief lands on the same response minutes later. There is no Anthropic webhook, no platform webhook, and no `ANTHROPIC_WEBHOOK_SIGNING_KEY` in this quickstart.

This is why `src/bot.ts` awaits the turn instead of firing and forgetting. The Slack and WhatsApp adapters need the opposite (ack the platform webhook in seconds, post through their API later); on web, returning early closes the only channel the reply can travel on.

Porting to a webhook surface also changes where sessions come from. There is no browser to create one, so the handler creates a session for each new platform thread and keeps the mapping (thread metadata, or a small table) -- the web shortcut of using the session ID as the conversation ID doesn't travel.
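One way that mapping might look, as a sketch rather than code from this quickstart. `makeSessionResolver` is a hypothetical name, `createSession` stands in for a call to `sessions.create()` that returns the new ID, and the in-memory `Map` stands in for thread metadata or a table.

```typescript
// Hypothetical helper: platform thread ID -> session ID, created on first use.
function makeSessionResolver(createSession: () => Promise<string>) {
  // Assumption: an in-memory Map; a real port needs durable storage here.
  const byThread = new Map<string, Promise<string>>();

  return function sessionFor(threadId: string): Promise<string> {
    const existing = byThread.get(threadId);
    if (existing) return existing;

    const created = createSession().catch((err: unknown) => {
      byThread.delete(threadId); // let the next message retry the create
      throw err;
    });
    // Store the promise, not the ID, so concurrent messages share one create.
    byThread.set(threadId, created);
    return created;
  };
}
```

Caching the promise only covers a single process; across instances, a unique constraint on the thread ID column does the same job.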

### Previews stream the message being written

The bridge opens the event stream with `event_deltas: ["agent.message"]` (`src/managed-agents.ts`). That one query param is the whole token-streaming feature, and it is always on here. With it, three things arrive for every agent message instead of one: `event_start` (the id a buffered `agent.message` will carry), a run of `event_delta` text fragments while the model writes, then the buffered `agent.message` itself. On `event_start` the bridge opens a streamed `thread.post(asyncIterable)` so the bubble appears immediately; each fragment is pushed straight through; the buffered event closes it.

Two rules make this safe to copy:

- **The buffered event is the truth.** Previews are best-effort, never persisted, and always a verbatim prefix of the final text, so reconciling means pushing the unsent remainder (`final.slice(sent.length)`) and ending the stream. A preview whose buffered event never comes (its model request errored) is closed by `span.model_request_end`.
- **No previews must mean no change.** In an org without session streaming, or on an `@anthropic-ai/sdk` without `event_deltas`, the same loop sees only buffered events and posts each one whole. That is the entire pre-streaming behavior, preserved as the degraded path rather than as a second code path.
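Both rules fit in one small event handler. In this sketch, the `Poster` interface wrapping `thread.post()` and `makeReconciler` are hypothetical.

```typescript
// The event fields this handler reads.
type TurnEvent =
  | { type: "event_start"; event: { id: string } }
  | { type: "event_delta"; event_id: string; delta: { content: { text: string } } }
  | { type: "agent.message"; id: string; content: { text: string }[] }
  | { type: "span.model_request_end" };

// Hypothetical wrappers around streamed and whole thread.post() calls.
interface PreviewSink {
  push(text: string): void;
  end(): void;
}
interface Poster {
  openStream(): PreviewSink;
  postWhole(text: string): void;
}

function makeReconciler(poster: Poster) {
  const previews = new Map<string, { sink: PreviewSink; sent: string }>();

  return function handle(event: TurnEvent): void {
    switch (event.type) {
      case "event_start":
        previews.set(event.event.id, { sink: poster.openStream(), sent: "" });
        break;
      case "event_delta": {
        const preview = previews.get(event.event_id);
        if (!preview) break; // no open bubble: the buffered event will carry this text
        preview.sink.push(event.delta.content.text);
        preview.sent += event.delta.content.text;
        break;
      }
      case "agent.message": {
        const final = event.content.map((block) => block.text).join("");
        const preview = previews.get(event.id);
        if (!preview) {
          poster.postWhole(final); // degraded path: no preview was ever opened
          break;
        }
        const remainder = final.slice(preview.sent.length);
        if (remainder) preview.sink.push(remainder);
        preview.sink.end();
        previews.delete(event.id);
        break;
      }
      case "span.model_request_end":
        // No more deltas are coming: close any preview that was never reconciled.
        previews.forEach((preview) => preview.sink.end());
        previews.clear();
        break;
    }
  };
}
```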

### The activity feed is a second lane

The web adapter v1 carries message text only (no tool or data parts), so progress does not travel through `thread.post`. Instead the bridge reports every progress event -- `agent.tool_use` with a short input hint, `agent.tool_result`, `agent.thinking` (start-only: Managed Agents reports that the model is reasoning, not what it is reasoning about), `span.model_request_start`, retries -- through the `TurnHooks.activity` callback, and `src/app.ts` fans those out per thread on `GET /api/activity?conversation=...`. The page tails it with an `EventSource` while a turn runs. The feed itself stores nothing: a tab that attaches mid-turn sees only the rest of the turn, and the chat lane stays pure Chat SDK.
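A store-nothing fan-out of that kind is roughly a map of listener sets. `ActivityHub`, `Activity`, and `toSseFrame` are hypothetical names for this sketch, not the contents of `src/activity.ts`.

```typescript
// Assumed payload for one line in the feed.
interface Activity {
  kind: string;
  detail?: string;
}
type ActivityListener = (item: Activity) => void;

// Hypothetical in-process hub: no buffer, so late subscribers miss earlier items.
class ActivityHub {
  private listeners = new Map<string, Set<ActivityListener>>();

  subscribe(conversationId: string, listener: ActivityListener): () => void {
    const group = this.listeners.get(conversationId) ?? new Set<ActivityListener>();
    this.listeners.set(conversationId, group);
    group.add(listener);
    // Call the returned function when the SSE connection closes.
    return () => {
      group.delete(listener);
      if (group.size === 0 && this.listeners.get(conversationId) === group) {
        this.listeners.delete(conversationId);
      }
    };
  }

  publish(conversationId: string, item: Activity): void {
    this.listeners.get(conversationId)?.forEach((listener) => listener(item));
  }
}

// One SSE message: a data line followed by a blank line.
function toSseFrame(item: Activity): string {
  return `data: ${JSON.stringify(item)}\n\n`;
}
```

The activity hook would call `publish`, and the `/api/activity` route would `subscribe` with a listener that writes `toSseFrame(item)` to its response.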

What survives the turn is the **tool-call trace**. The bridge collects every `agent.tool_use` (name plus input hint, failures marked from `agent.tool_result`) and posts the list as a fenced ` ```tools ` message when the turn ends cleanly; `/api/history` re-derives the same trace from the event log, so a reload or replay keeps it. The page renders it as a collapsed, expandable list -- plain text only, because tool inputs can quote text from pages the agent read. Like the card below, the trace message itself is never stored (see `toolsFence` in `src/brief.ts`). One porting caveat: unlike the card, the trace is a plain text post, so a non-web adapter shows the raw fence -- filter it out or re-render it per surface before shipping there.
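Deriving the trace from events can be a single pure function, so the live turn and the history route can share it. This sketch is not `toolsFence` itself: `buildToolsFence`, the line format, and the 80-character hint cap are the sketch's own.

```typescript
// Only the event fields this sketch reads.
type ToolEvent =
  | { type: "agent.tool_use"; id: string; name: string; input: Record<string, unknown> }
  | { type: "agent.tool_result"; tool_use_id: string; is_error?: boolean | null };

const FENCE = "`".repeat(3);

// Hypothetical builder: one line per tool call, or null if no tool ran.
function buildToolsFence(events: ToolEvent[]): string | null {
  const failed = new Set<string>();
  for (const event of events) {
    if (event.type === "agent.tool_result" && event.is_error) failed.add(event.tool_use_id);
  }

  const lines: string[] = [];
  for (const event of events) {
    if (event.type !== "agent.tool_use") continue;
    // Hints can quote untrusted pages: collapse backticks and newlines so a
    // hint cannot close the fence early. The 80-character cap is arbitrary.
    const hint = JSON.stringify(event.input).replace(/[`\s]+/g, " ").trim().slice(0, 80);
    lines.push(`${event.name}: ${hint}${failed.has(event.id) ? " (failed)" : ""}`);
  }

  return lines.length === 0 ? null : [`${FENCE}tools`, ...lines, FENCE].join("\n");
}
```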

### The card is one post, two renderings

`runTurn` closes every research turn (any turn that called `web_search`) with a Chat SDK **card** built in `src/card.tsx`: JSX (`@jsxImportSource chat`) with a `LinkButton` to the session's Console trace, plus a `fallbackText`. On Slack or Teams the JSX renders natively (Block Kit / Adaptive Cards). The web adapter has no card renderer in v1 and sends `fallbackText` instead, so the fallback is a fenced ` ```card ` block of JSON and `web/app.tsx` renders that fence as a styled card.

Two details worth keeping if you copy the pattern:

- **The page validates the fence strictly** (numeric stats, session ID shape) before the JSON becomes a link, because agent-authored text flows through the same renderer and a prompt-injected page could imitate the fence. Worst case after validation is a cosmetic box linking to the Anthropic Console.
- **The card is never stored.** It isn't an `agent.message`, so it doesn't exist in the session's event log. `/api/history` re-derives it from the log instead -- `agent.tool_use` events and `processed_at` timestamps per turn -- which is a nice proof that the event log really is the single source of truth.
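The strict validation in the first detail could look like this. The field names (`sessionId`, `searches`, `seconds`), the ID pattern, and the `consoleBase` parameter are hypothetical.

```typescript
// Hypothetical card payload.
interface CardData {
  sessionId: string;
  searches: number;
  seconds: number;
}

// Placeholder ID pattern.
const SESSION_ID = /^[A-Za-z0-9_-]{1,128}$/;

function isNonNegative(value: unknown): value is number {
  return typeof value === "number" && Number.isFinite(value) && value >= 0;
}

// Returns null for anything that is not a well-formed card body.
function parseCardFence(body: string): CardData | null {
  let raw: unknown;
  try {
    raw = JSON.parse(body);
  } catch {
    return null;
  }
  if (typeof raw !== "object" || raw === null) return null;

  const { sessionId, searches, seconds } = raw as Record<string, unknown>;
  if (typeof sessionId !== "string" || !SESSION_ID.test(sessionId)) return null;
  if (!isNonNegative(searches) || !isNonNegative(seconds)) return null;
  return { sessionId, searches, seconds }; // copy known fields, drop the rest
}

// The base URL comes from page code, never from the fence.
function traceUrl(card: CardData, consoleBase: string): string {
  return `${consoleBase}/${encodeURIComponent(card.sessionId)}`;
}
```

Because the link is assembled from a fixed base plus a validated ID, an imitated fence cannot choose where it points.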

### Stream first, then send

`src/managed-agents.ts` opens `events.stream()` before `events.send()`. The stream only delivers events emitted after it opens, so the reverse order can miss the start of the turn.
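A minimal sketch of the ordering. `EventsClient` is a hypothetical, simplified stand-in for the SDK's `events.stream()` and `events.send()` (the real signatures differ), and `isTurnEnd` is left to the caller.

```typescript
interface StreamedEvent {
  type: string;
}

// Hypothetical, simplified client; not the SDK's actual signatures.
interface EventsClient {
  stream(sessionId: string): Promise<AsyncIterable<StreamedEvent>>;
  send(sessionId: string, text: string): Promise<void>;
}

async function collectTurn(
  client: EventsClient,
  sessionId: string,
  text: string,
  isTurnEnd: (event: StreamedEvent) => boolean,
): Promise<StreamedEvent[]> {
  // Await the open first: events emitted before this point are not delivered.
  const stream = await client.stream(sessionId);
  await client.send(sessionId, text);

  const seen: StreamedEvent[] = [];
  for await (const event of stream) {
    seen.push(event);
    if (isTurnEnd(event)) break;
  }
  return seen;
}
```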

### The response is the progress UI

There is no typing indicator on web (`startTyping` is a no-op in the web adapter). `useChat` derives `status` from the response itself: it sits at `"streaming"` from the moment the adapter opens the stream until the turn ends, so the page shows a working indicator for the whole research run with no extra plumbing. The agent's "on it" acknowledgment (a real `agent.message`, prompted in `setup/agent-config.ts`) is the durable progress signal.

### getUser is the security boundary

Slack and WhatsApp sign every webhook; a browser request proves nothing. The `getUser` function in `src/bot.ts` is where identity comes from, for every route that exposes a conversation: the web adapter calls it on each `/api/chat` POST, and `src/app.ts` runs the same check (via `authenticate`) before `/api/activity`, `/api/sessions`, and `/api/history`. Returning `null` produces a 401 everywhere.

The demo's `getUser` accepts everyone as the same `local` user, which is exactly right on `localhost` and exactly wrong anywhere else: anyone who can reach the port can run research turns on your bill, list your sessions, and replay their transcripts. `src/main.ts` binds to loopback (`127.0.0.1`) by default for that reason.

Before exposing it, replace `getUser` with your real session lookup (NextAuth, Clerk, a session cookie) -- and scope the session routes to the resolved user, e.g. by writing the user ID into session `metadata` at create time and filtering on it in `listSessions` and `ownedSession`.
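A sketch of the session-cookie variant plus the per-user filter. The cookie name `sid`, the metadata key `user_id`, the `lookupToken` callback (your login store), and all function names are assumptions; adapt the return value to whatever shape `getUser` expects.

```typescript
interface AppUser {
  id: string;
}
interface SessionSummary {
  id: string;
  metadata: Record<string, string>;
}

// Minimal Cookie header parser: returns the raw value for one key.
function readCookie(header: string | null, key: string): string | null {
  for (const part of (header ?? "").split(";")) {
    const [cookieName, ...value] = part.trim().split("=");
    if (cookieName === key) return value.join("=");
  }
  return null;
}

// Hypothetical core of a real getUser: null means the caller gets a 401.
async function resolveUser(
  cookieHeader: string | null,
  lookupToken: (token: string) => Promise<AppUser | null>,
): Promise<AppUser | null> {
  const token = readCookie(cookieHeader, "sid"); // assumed cookie name
  return token ? lookupToken(token) : null;
}

// Assumes user_id was written into metadata when the session was created.
function visibleTo(user: AppUser, sessions: SessionSummary[]): SessionSummary[] {
  return sessions.filter((session) => session.metadata.user_id === user.id);
}
```

Filtering the list only hides sessions from the sidebar; the same `user_id` comparison has to run in the ownership check, or a guessed ID still replays.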

### Why bash is off

The agent reads arbitrary, untrusted web pages. A prompt-injected page plus an auto-approved shell plus open egress is an exfiltration path, and this chat UI offers no approval surface to gate it. So `setup/create-agent.ts` disables bash (`configs: [{ name: "bash", enabled: false }]`) and the brief runs on web search, web fetch, and the file tools. Re-enable bash only where a human can approve tool calls (`permission_policy: { type: "always_ask" }` plus a client that answers `user.tool_confirmation`).

One tool you'll see in the logs that you didn't enable: `repl`. It's the toolset's built-in programmatic tool calling. The agent writes short scripts that compose the tools you did enable (`await web_search(...)` in a loop, for example), and the scripts run inside the same session sandbox. It isn't individually configurable: the per-tool `configs` names are `bash, edit, glob, grep, read, web_fetch, web_search, write`.
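The bash rule can be encoded so that enabling it without an approval path isn't possible by accident. `toolConfigs` and the `ToolConfig` type are hypothetical, and placing `permission_policy` on the per-tool entry is an assumption to check against the SDK's types.

```typescript
// The configurable names; `repl` is deliberately absent.
type ToolName =
  | "bash" | "edit" | "glob" | "grep"
  | "read" | "web_fetch" | "web_search" | "write";

// Hypothetical local type; assumes permission_policy is set per entry.
interface ToolConfig {
  name: ToolName;
  enabled: boolean;
  permission_policy?: { type: "always_ask" | "always_allow" };
}

// Bash is either off, or on behind a human approval. Never on and auto-approved.
function toolConfigs(hasApprovalSurface: boolean): ToolConfig[] {
  return hasApprovalSurface
    ? [{ name: "bash", enabled: true, permission_policy: { type: "always_ask" } }]
    : [{ name: "bash", enabled: false }];
}
```

This chat UI corresponds to `toolConfigs(false)`.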

The environment uses unrestricted egress because networking posture follows what's in the sandbox. Here the sandbox holds no secrets and no shell, so there is nothing for a hostile page to steal or run. The residual risk (a fetched URL encoding chat content) is real for any web-researching agent. If your fork handles sensitive conversations, switch to `limited` networking with an allowlist.

---

## Gotchas

### Token previews are gated per org

The SDK (`@anthropic-ai/sdk` 1.0 or later here) sends `event_deltas` and ships the `accumulateManagedAgentsEvent` helper, both under the standard `managed-agents-2026-04-01` beta header it adds for you. The streaming feature itself is still enabled per organization while the 2026-07-01 update rolls out. In an org that doesn't have it yet, everything works but nothing streams: the `event_deltas` query param is silently ignored, no `event_start` ever arrives, and every reply posts whole. The cause is the org's rollout status, not your code.

### Stop abandons the response, not the research

The Stop button (it replaces Send while a turn runs) aborts the browser's request. The bridge does not watch that signal, so the Managed Agents turn keeps running server-side and a message you send right afterwards queues behind it. Don't read "I pressed stop and the next answer took ages" as a hang. The bridge discards the abandoned turn's replies rather than posting them into your new request, but the event log keeps them: pick the chat again from the sidebar after the turn finishes and it replays everything, including those replies.

### Restarts are free, but live turns aren't

Because the state is the sessions API, restarting `npm run dev` costs nothing: the sidebar and every transcript come back. The exception is a turn in flight at restart -- its held response dies with the process, and the browser shows a network error. The session finishes the turn server-side anyway; reopen the chat from the sidebar and the replies are there.

### Markdown renders for real now

`thread.post()` takes standard markdown. On Slack or WhatsApp the Chat SDK converts it to the platform's markup; on web it passes through and `web/app.tsx` renders it with `react-markdown`. The system prompt still bans headings, tables, and code fences, not because they'd break, but because the output is a chat bubble and the analyst should read like a colleague texting, not a report generator.

### Don't put a default proxy in front of it

The `/api/chat` response stays open for the whole research turn, minutes at a time. `src/main.ts` disables Node's own request timeout (`requestTimeout: 0`; the socket inactivity timeout is already off by default), but a reverse proxy or load balancer in front will reap a quiet response at its own default (often 60 seconds) and the browser sees a network error right when the brief was due. Locally there is nothing in between; when you deploy, raise the proxy's idle/read timeout for this route.
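The Node side amounts to a couple of server options. A sketch with plain `node:http` (the shipped host may pass them through its own server wrapper); `buildServer` is a hypothetical name, and the explicit `headersTimeout` is an addition of this sketch.

```typescript
import { createServer } from "node:http";
import type { RequestListener, Server } from "node:http";

// Hypothetical helper around http.createServer.
function buildServer(handler: RequestListener): Server {
  return createServer(
    {
      requestTimeout: 0, // no limit on receiving the full request
      // The default is min(requestTimeout, 60s), so set it explicitly to keep
      // a bound on clients that trickle their headers.
      headersTimeout: 60_000,
    },
    handler,
  );
  // server.timeout (socket inactivity) already defaults to 0, meaning off.
}
```

Start it with `buildServer(handler).listen(3000, "127.0.0.1")`. None of this reaches the proxy: on nginx, for example, the setting to raise is `proxy_read_timeout`, which defaults to 60 seconds.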

---

## Setup checklist

1. `cp .env.example .env`, then add Anthropic auth: uncomment and fill in `ANTHROPIC_API_KEY`, or run `ant auth login` once and leave it out (the SDK discovers CLI credentials). Token previews are part of the 2026-07-01 Managed Agents update; use an org that has it.
2. `npm install` (needs Node ≥ 22.9 and `@anthropic-ai/sdk` ≥ 1.0; `package.json` already says so).
3. `npm run setup` → copy the printed `CLAUDE_AGENT_ID` and `CLAUDE_ENVIRONMENT_ID` into `.env`.
4. `npm run dev` → open `http://localhost:3000` → **New chat** → ask for a brief on any topic. Expect the acknowledgment within seconds, the activity feed filling with searches for a minute or three, the brief typing itself out, then a collapsed tool-call trace and the **Brief ready** card with the turn's stats and a link to the session trace. Restart the server and reload to see the sidebar and transcript come back from the sessions API.

---

## Deploying off the Node server

The four `/api` routes are one platform-neutral Hono app (`src/app.ts`) whose imports are all Web-standard. `src/main.ts` is the shipped host (the local Node server, which also builds the page on request), but any host that can run a fetch handler can mount the same app: use `deployedApi()` instead of `api`, and serve the page statically (lift the esbuild recipe from `bundleApp` in `src/main.ts`, and keep the `process.env.NODE_ENV` define, which React needs).

What changes when you leave the Node server:

- **Credentials travel as platform config.** Set `ANTHROPIC_API_KEY`, `CLAUDE_AGENT_ID`, and `CLAUDE_ENVIRONMENT_ID` as env vars or secrets on the platform. CLI credentials (`ant auth login`) only exist on your machine, which is why a deployed host mounts `deployedApi()`: it 500s with a named variable when config is missing, instead of failing deep inside the SDK on the first call. One requirement on the host: the Anthropic client reads `process.env` at module scope (`src/managed-agents.ts`), so secrets must be in `process.env` before imports run -- on non-Node runtimes, enable the platform's Node-compat env shim.
- **Mind the duration cap.** `/api/chat` holds its response open for the whole research turn, minutes at a time. Serverless synchronous function limits are often seconds; verify the platform allows long streaming responses before relying on it, or move the turn into a queue.
- **Gate the deploy before it exists.** The demo `getUser` trusts every caller, so an unprotected URL lets anyone research on your bill and read every transcript. Turn on the platform's access protection first, and treat it as a stopgap until `getUser` is real.
- **The activity feed is per-instance.** Its fan-out is in-process (`src/activity.ts`). A host that routes `/api/activity` to a different instance than the turn's `/api/chat` shows an empty feed for that turn. Cosmetic: the chat lane is unaffected.
- **So is message dedup.** The Chat SDK's message dedup lives in `createMemoryState()`. Duplicate deliveries of the same message ID could each start a turn. `useChat` sends each message once, so this matters when you add retries or a second surface; `createRedisState()` is the fix (see the multi-instance note below).
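The fail-early behavior described for `deployedApi()` can be sketched as a wrapper around any fetch handler. `withConfigCheck`, `missingConfig`, and the error text are hypothetical; only the three variable names come from this guide.

```typescript
type Env = Record<string, string | undefined>;
type FetchHandler = (request: Request) => Promise<Response>;

const REQUIRED_VARS = ["ANTHROPIC_API_KEY", "CLAUDE_AGENT_ID", "CLAUDE_ENVIRONMENT_ID"];

// Unset and empty-string values both count as missing.
function missingConfig(env: Env): string[] {
  return REQUIRED_VARS.filter((key) => !env[key]);
}

// Hypothetical wrapper: 500 with variable names (never values) before any SDK call.
function withConfigCheck(env: Env, handler: FetchHandler): FetchHandler {
  return async (request) => {
    const missing = missingConfig(env);
    if (missing.length > 0) {
      return new Response(`Missing configuration: ${missing.join(", ")}`, { status: 500 });
    }
    return handler(request);
  };
}
```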

---

## Debugging a failed run

| Symptom | Likely cause |
|---|---|
| Every request fails with a generic `404 not found`, starting with the first one | The org has no Managed Agents access at all (the SDK sends the `managed-agents-2026-04-01` beta header on every call). Use an org that does; it's not your code |
| Replies arrive but never stream | The org doesn't have session streaming enabled (no `event_start` ever arrives), or the SDK in `node_modules` is older than 0.109.0 and doesn't know `event_deltas`. Everything else still works |
| Page loads but Send does nothing, `/api/chat` red in the network tab | The server isn't running, or the tab is pointed at a stale port. `npm run dev` and reload |
| `EADDRINUSE` on startup | A forgotten server still holds the port. `lsof -ti:3000 -sTCP:LISTEN \| xargs kill`, then start exactly one |
| `/api/chat` returns 401 | `getUser` returned `null` or threw. The shipped demo never 401s; this appears once you wire in real auth |
| `/api/history` returns 404 for a session you can see in the Console | `ownedSession` rejected it: the session belongs to a different agent than `CLAUDE_AGENT_ID`, or it's archived. The sidebar only lists this agent's sessions for the same reason |
| "This session has ended on the server" | The session behind the conversation was archived, deleted, or terminated (or `.env` now points at a different agent). Start a new chat; the old transcript is still in the Console |
| `400 Invalid agent ID` | `.env` still has the `agent_...` placeholder. Re-paste from `npm run setup` |
| Acknowledgment arrives, then a network error instead of the brief | Something between the browser and the server reaped the long-lived response. Hit the server directly, or raise the proxy's idle timeout. The turn finished server-side: reopen the chat from the sidebar to see it |
| "I lost my connection mid-research, but the work continues on the server" | The Anthropic event stream dropped mid-turn. Don't resend (that would queue a duplicate research run); reopen the chat from the sidebar once the turn finishes |
| Replaying the same request with `curl` returns an empty assistant turn | The Chat SDK dedupes processed message IDs through the state adapter. Mint a new message `id` per request; `useChat` always does |
| `Research run stopped early (retries_exhausted)` | The model or sandbox hit repeated errors (`session.error` lines in the server log say which, commonly model overload). Transient: send the message again |
| "The agent asked for an approval this bridge doesn't handle" | The agent config was edited to include an `always_ask` tool or a custom tool. This bridge has no approval surface, and the session stays parked waiting for the confirmation -- fix the config (`always_allow`, or build the `user.tool_confirmation` round-trip) and start a new chat; the stuck conversation stays stuck |

---

## Production notes

- Changed `setup/agent-config.ts`? Run `npm run update-agent`. It pushes the new name, model, and system prompt onto the existing agent as a new version (`agents.update`): running sessions keep their pinned version, new chats use the latest. Never re-run `npm run setup` for this -- it would create a duplicate agent.
- Replace the demo `getUser` with your real session lookup and return `null` for anonymous requests. This is the only thing between the public internet and your API budget. Then scope sessions per user: write the resolved user ID into session `metadata` on create and filter on it in `listSessions`/`ownedSession`, so one user cannot list or replay another's conversations.
- Deploy anywhere that lets a response stream stay open for minutes: a VM or container running `npm start` works once you set `HOST` to your bind address (the default `127.0.0.1` is loopback-only on purpose). For serverless hosts, see "Deploying off the Node server" above.
- Multiple server instances need two things: swap `createMemoryState()` for `createRedisState()` (set `REDIS_URL`) so the Chat SDK's message dedup holds across instances, and route each conversation to one instance (sticky sessions on the conversation ID) -- the turn serialization in `src/managed-agents.ts` is process-local, and two instances streaming the same session would each post every reply.
- Gate spend even behind auth: check the resolved user ID against an allowlist in `getUser`, or rate-limit per thread in the message handler.
- Proactive sends (scheduled briefs) have no path on web v1: the adapter can only write during a request it is answering. Use one of the push-capable adapters (Slack, Telegram, WhatsApp) for anything the bot initiates.
- The server log carries event types, tool names, and session IDs, never message content. Keep it that way if you add logging, and give the sink a retention policy.
- Cleanup when you're done with the demo (archive is permanent; archiving the agent also hides its sessions from the sidebar):

```bash
# Run from the project root: archives the agent and environment named in .env
node --env-file-if-exists=.env --input-type=module -e 'const client = new (await import("@anthropic-ai/sdk")).default();
await client.beta.agents.archive(process.env.CLAUDE_AGENT_ID);
await client.beta.environments.archive(process.env.CLAUDE_ENVIRONMENT_ID);'
```
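
For the spend-gating note, one possible shape is an allowlist check followed by a sliding-window limit per thread. `makeSpendGate` and its parameters are hypothetical, and the in-memory window is process-local, so multiple instances would need shared storage for it.

```typescript
// Hypothetical gate: call before starting a turn; false means refuse it.
function makeSpendGate(allowed: Set<string>, maxTurns: number, windowMs: number) {
  // Assumption: single instance. Thread ID -> start times of recent turns.
  const starts = new Map<string, number[]>();

  return function mayStartTurn(userId: string, threadId: string, now = Date.now()): boolean {
    if (!allowed.has(userId)) return false;

    // Keep only the turns that started inside the window.
    const recent = (starts.get(threadId) ?? []).filter((time) => now - time < windowMs);
    const permitted = recent.length < maxTurns;
    if (permitted) recent.push(now); // refused attempts do not use up the budget
    starts.set(threadId, recent);
    return permitted;
  };
}
```

A per-thread limit resets whenever someone opens a new chat; key the map on the user ID instead if you want a cap per person.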
